# Reading Schwab accounts

These rules cover a read of Schwab, a custodian. Such a read pulls a household's accounts, balances, positions, tax lots, gains, transactions, money movement or alerts. The rules say only what is particular to Schwab's answers. Everything else, including the fields the read fills and the status it returns, follows the read's own instructions.

**Find the household's accounts with `schwab-as-list-account-owners`.** Search it by each household member's name. It gives each person's `role` on the account, which tells an owner apart from someone who only has authority over the account. `schwab-as-list-accounts` takes a name too, but returns no role.
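
A minimal sketch of that search, assuming a hypothetical callable `list_account_owners` stands in for the tool. It groups the rows by `accountKey` and keeps each holder's `role`. A joint account may turn up in more than one member's search, so the sketch lists each holder only once.

```python
from typing import Callable


def holders_by_account(
    members: list[str],
    list_account_owners: Callable[[str], list[dict]],  # hypothetical tool wrapper
) -> dict[str, list[dict]]:
    """Search once per member and group holders by account key (internal use only)."""
    found: dict[str, list[dict]] = {}
    for member in members:
        for row in list_account_owners(member):
            # The role is kept exactly as returned.
            holder = {k: v for k, v in row.items() if k != "accountKey"}
            holders = found.setdefault(row["accountKey"], [])
            if holder not in holders:  # skip repeats from overlapping searches
                holders.append(holder)
    return found
```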

**Pass the account keys you were handed.** Schwab returns each account as a masked number, such as `****1234`, together with an `accountKey`. Every tool that takes an account takes the key. The masked number is not a valid input. A key is good for this conversation only. Never return one in a field.
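
One way to keep the two identifiers apart is sketched here. It assumes each account is a dictionary holding `accountKey` next to its masked number. The helper names are hypothetical.

```python
def keys_for_tool(accounts: list[dict]) -> list[str]:
    """Hypothetical helper: what goes into a tool call is the key, never the mask."""
    return [account["accountKey"] for account in accounts]


def account_for_output(account: dict) -> dict:
    """Hypothetical helper: copy the account without its conversation-only key."""
    return {field: value for field, value in account.items() if field != "accountKey"}
```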

**An account's date opened is its `establishedDate`.** `schwab-as-list-accounts` and `schwab-as-list-profiles` return it. `linkedToMasterDate` is the date the account was linked to the firm's master account, not the date it was opened. `schwab-as-list-account-owners` returns only `linkedToMasterDate`, so read the date opened from `schwab-as-list-accounts`.
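
A minimal sketch of that lookup, assuming rows from both tools carry the same `accountKey`. The function name is hypothetical. There is deliberately no fallback to `linkedToMasterDate`.

```python
from typing import Optional


def dates_opened(owner_rows: list[dict], account_rows: list[dict]) -> dict[str, Optional[str]]:
    """Map each account found via the owners tool to its establishedDate, or None."""
    # Assumption: both tools identify an account by the same accountKey.
    established = {row["accountKey"]: row.get("establishedDate") for row in account_rows}
    # None means no date opened was returned; linkedToMasterDate is never substituted.
    return {row["accountKey"]: established.get(row["accountKey"]) for row in owner_rows}
```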

**Only read, and leave the alert inbox as you found it.** Every Schwab tool reads, but one of them also changes something: `schwab-as-list-alert-details` marks each alert it returns as viewed in the advisor's Schwab alert inbox, in the advisor's name. Never call it to fill a field. Call it only when the advisor asks what an alert says, and tell them first that reading the alert marks it as viewed. `schwab-as-list-alerts` gives each alert's subject, type, priority, status, reply type and date. That is all a read needs. An alert is open when its status is New or its reply type asks for action. The service-request status feed only reads, so you may use it.

**Alert and status-feed dates are Eastern Time.** Leave out the end date, which defaults to now. Schwab refuses an end date later than the present moment in Eastern Time. Alerts go back at most 18 months. The status feed goes back at most 90 days.
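
A minimal sketch of the two look-back limits. It assumes the 18 months are calendar months counted back from today's Eastern date, which may differ from how Schwab counts the boundary. The helper names are hypothetical, and no end date is produced.

```python
import calendar
from datetime import date, datetime, timedelta
from zoneinfo import ZoneInfo


def today_eastern() -> date:
    """Today's date in Eastern Time (needs a time zone database on the machine)."""
    return datetime.now(ZoneInfo("America/New_York")).date()


def months_before(day: date, months: int) -> date:
    """Step back whole calendar months, capping the day at the end of a short month."""
    year, month0 = divmod(day.year * 12 + (day.month - 1) - months, 12)
    last_day = calendar.monthrange(year, month0 + 1)[1]
    return date(year, month0 + 1, min(day.day, last_day))


def earliest_start(source: str, today: date) -> date:
    """Earliest start date for "alerts" or "status" (hypothetical labels)."""
    if source == "alerts":
        return months_before(today, 18)  # assumption: calendar months
    if source == "status":
        return today - timedelta(days=90)
    raise ValueError(f"unknown source: {source}")
```

A call such as `earliest_start("alerts", today_eastern())` gives the oldest start date worth asking for.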

**A transactions window takes both dates.** `schwab-as-list-transactions` refuses `filterStartDate` without `filterEndDate`, and the reverse. Supply both, or neither for its default window.
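
A small guard can enforce the pairing before the call. The function name is hypothetical.

```python
from typing import Optional


def transactions_window(start: Optional[str], end: Optional[str]) -> dict[str, str]:
    """Build the date filter: both dates, or neither for the default window."""
    if start is None and end is None:
        return {}  # the tool applies its default window
    if start is None or end is None:
        raise ValueError("filterStartDate and filterEndDate must be supplied together")
    return {"filterStartDate": start, "filterEndDate": end}
```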

**Cost-basis data can be closed to the advisor's login.** The unrealized gain, tax lot, realized gain and cost-basis preference tools can return `401 Unauthorized` while every other tool answers. That happens when the advisor's login isn't entitled to cost-basis data. Treat the response as the tool's error and quote it. Mark the gain, lot, holding-period and cost-basis fields as not available. Never work out a gain, a cost or a holding period from transactions or positions instead.
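
A minimal sketch of that handling, assuming a hypothetical `ToolError` exception that carries the status code and message. The output field names are hypothetical too.

```python
from typing import Callable


class ToolError(Exception):
    """Hypothetical error raised by a tool wrapper."""

    def __init__(self, status: int, message: str):
        super().__init__(message)
        self.status = status
        self.message = message


# Hypothetical names for the fields that depend on cost-basis data.
COST_BASIS_FIELDS = ("gain", "lots", "holdingPeriod", "costBasis")


def read_cost_basis(call_tool: Callable[[], dict]) -> dict:
    """Return the tool's answer, or quote a 401 and mark the fields not available."""
    try:
        return call_tool()
    except ToolError as error:
        if error.status != 401:
            raise  # other errors follow the read's own instructions
        result = {field: "not available" for field in COST_BASIS_FIELDS}
        result["error"] = error.message  # quoted as given; nothing is computed instead
        return result
```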

**Return each account holder with the role Schwab gives.** The role is the `role` value from `schwab-as-list-account-owners`.

**Schwab reports no account beneficiaries.** Mark every beneficiary field "— not available (Schwab doesn't report account beneficiaries)". A name on a money-movement instruction is the payee of that instruction. It is never an account's beneficiary.

**Leave out IDs, and leave out contact details unless asked.** Never return a position, lot, transaction, alert or feed ID. Never return a taxpayer ID, even masked. Schwab returns email addresses, phone numbers and mailing addresses in full, in account profiles, document preferences and the status feed. Leave them out of every field and document unless the advisor asked for them. When the advisor asks what contact details Schwab has on file for a client, give the ones Schwab returned. The counterparty on a money movement can include a bank account number. Return the counterparty's name, and mask any account number in it.

**Carry values in the form Schwab gives them, and say what that form means.**

- Amounts come back as numbers. The day change comes back as text, such as `+$8.84(0.77%)`. Carry that text as given. An amount in parentheses with no sign is a loss or a negative amount. Carry it as given, and mark it as a loss.
- A holding period comes back as a number of days or as a label meaning long-term. A number of days means the lot is short-term. Carry the holding period as given.
- The "percent of account" figure is a fraction from 0 to 1. It is a share of the account's long securities market value, not of the account's total value. `0.2479` means 24.79% of the securities held long. Carry it as given. Put the position's market value and the account's long securities market value beside it. Never convert it.
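
The three rules above share one shape: keep the value untouched and put its meaning beside it. This sketch marks an amount in parentheses with no sign as a loss. The output field names are hypothetical.

```python
from typing import Union


def describe_amount(text: str) -> dict:
    """Carry the text as given and flag a loss."""
    # An amount in parentheses with no sign is a loss or a negative amount.
    head = text.strip()
    return {"value": text, "loss": head.startswith("(")}


def describe_holding_period(period: Union[int, str]) -> dict:
    """A number of days means short-term; any other value is the long-term label."""
    is_days = str(period).strip().isdigit()
    return {"value": period, "term": "short-term" if is_days else "long-term"}


def describe_percent(fraction: float, market_value: float, long_value: float) -> dict:
    """Keep the 0-to-1 fraction unconverted, next to the two values behind it."""
    return {
        "percentOfAccount": fraction,
        "positionMarketValue": market_value,
        "longSecuritiesMarketValue": long_value,
    }
```

The parentheses in `+$8.84(0.77%)` hold the percentage change and follow a plus sign, so the sketch does not flag that value as a loss.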

**A holding can come back in more than one row.** Schwab lists a security once for each way it is held. One row can be of type Cash and another of type Margin. Return them as one holding. Add the rows' quantities, market values and percentages together. Say in `notes` which holdings you combined.

**Balances carry their as-of time.** Read balances with `schwab-as-list-balances`, even for one account. It is the only balance tool that returns an as-of time, and that time is Eastern Time. Carry the as-of time with every balance and position figure. Where a figure has none, say so. Never give today's date in its place.
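
A minimal sketch of pairing a figure with its time. The field names and the wording of the missing-time message are assumptions.

```python
from typing import Optional


def with_as_of(value: float, as_of: Optional[str]) -> dict:
    """Attach the as-of time, or say it is missing. The clock is never consulted."""
    # "value" and "asOf" are hypothetical output field names.
    label = f"{as_of} (Eastern Time)" if as_of else "no as-of time given"
    return {"value": value, "asOf": label}
```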

**Report accounts Schwab rejects.** The tools that take several accounts list any account they couldn't read under `invalidAccounts`. Say in `notes` which accounts those were. Name them by masked number. Never fill their fields from another account.

**Follow a list to its end.** Some lists come back one page at a time. Read every page before you fill a field from the list. If a page couldn't be read, say so in `notes`.
